# @quickdesign/cli

[![npm](https://img.shields.io/npm/v/@quickdesign/cli.svg?color=cb3837&label=npm)](https://www.npmjs.com/package/@quickdesign/cli)
[![node](https://img.shields.io/node/v/@quickdesign/cli.svg?color=339933)](https://www.npmjs.com/package/@quickdesign/cli)
[![license](https://img.shields.io/npm/l/@quickdesign/cli.svg?color=blue)](./LICENSE)

Command-line interface for [QuickDesign](https://quickdesign.io), built so that anyone (or any Claude Code agent) can drive the full QuickDesign stack from a terminal:

- **Generate** AI images (Nano Banana, GPT Image) and videos (Sora 2, Kling, **Seedance 2.0** including reference-to-video (r2v), UGC). Start a job, poll it, and save the result to disk in one command.
- **Smart Ad Creator** — turn a product URL into a single concept ad, or fan out 16 concepts in parallel (Advantage+).
- **Spy Brands** — query the competitor ad library: per-brand ads, cross-brand winners, this-week trends.
- **Brand DNA** — scrape a website's colors / fonts / logo, or run the full Claude-streamed Brand DNA extraction (voice, audience, offer).
- **Designs** — list, fetch, download, or archive your saved creatives directly from PostgREST.
- **Ship-ready** — JSON to stdout, diagnostics to stderr, exit codes for pipelines, optional `--human` pretty-print.
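
Because JSON goes to stdout and diagnostics go to stderr, a script can keep the two apart. A minimal sketch, assuming the CLI exits non-zero on failure; `qd_capture` is a hypothetical helper, not part of the CLI:

```bash
# Hypothetical helper: JSON goes to <file>, diagnostics go to <file>.err.
# Assumption: quickdesign exits non-zero when a command fails.
qd_capture() {
  local out="$1" rc=0
  shift
  quickdesign "$@" > "$out" 2> "$out.err" || rc=$?
  if [ "$rc" -ne 0 ]; then
    echo "quickdesign $1 failed (exit $rc); see $out.err" >&2
  fi
  return "$rc"   # pass the CLI's exit code on to the caller
}

# Example: qd_capture brands.json spy brands --search "Kizik"
```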

## Install

There are two ways to install. Pick whichever matches how you use Claude Code today.

### Option A — npm (CLI binary + skill bundle, classic)

```bash
npm install -g @quickdesign/cli
quickdesign init        # one-time bootstrap: doctor + skill + login
```

`npm install` puts the `quickdesign` binary on your PATH; `quickdesign init` then copies the Claude Code skill into `~/.claude/skills/quickdesign/`. Best for standalone CLI users and scripted/CI use.

### Option B — Claude Code plugin marketplace

```text
# Inside Claude Code:
/plugin marketplace add ottasilver/quickdesign-cli
/plugin install quickdesign@quickdesign

# Still need the binary on PATH for actual generation:
npm install -g @quickdesign/cli
```

The plugin distributes the skill (`SKILL.md` + `references/` + `pipelines/` + `models/`) under `~/.claude/plugins/quickdesign/`. New skill versions reach you whenever you run `/plugin marketplace update`, so there is no need to run `quickdesign init --skill-only --force` by hand. The `quickdesign` binary itself still ships via npm; the plugin stays lean by not bundling Node binaries.

If you already used Option A, you can keep it: the plugin install lives alongside `~/.claude/skills/quickdesign/` without conflict. For a clean switch, run `rm -rf ~/.claude/skills/quickdesign` after the plugin is installed.

Requires Node.js ≥ 18.17 either way.

> **`init` does NOT run automatically after `npm install`.** That would break CI/scripted installs and silently mutate `~/.claude/skills/` without consent. You run it once, on purpose, the first time you use the CLI on a machine. After that, every `quickdesign …` call just works.

`quickdesign init` does three things, each independently skippable:

1. **Doctor** — checks for `ffmpeg` / `ffprobe` (needed for multi-segment video pipelines). Warns + prints install hints if missing; never blocks.
2. **Skill install** — copies the bundled Claude Code skill into `~/.claude/skills/quickdesign/`. Refuses to overwrite existing files unless `--force`.
3. **Auth login** — opens the browser handshake (or falls back to terminal paste; see [Authentication](#authentication)).

```bash
quickdesign init                       # full bootstrap
quickdesign init --skill-only          # just install the skill
quickdesign init --no-skill            # skip skill, just doctor + login
quickdesign init --no-auth             # CI / scripted setups
quickdesign init --no-doctor           # skip ffmpeg check
quickdesign init --force               # overwrite existing skill files
quickdesign init --skill-dir ~/my/skills/quickdesign   # custom target
```
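
The doctor step only warns, so a pipeline that depends on `ffmpeg` may want its own blocking check. One way to do that with plain shell; `require_tools` is a hypothetical helper and not how the doctor itself is implemented:

```bash
# Hypothetical helper: report every tool missing from PATH and
# return non-zero if at least one is absent.
require_tools() {
  local tool missing=0
  for tool in "$@"; do
    if ! command -v "$tool" > /dev/null 2>&1; then
      echo "missing: $tool" >&2
      missing=1
    fi
  done
  return "$missing"
}

# Example: require_tools ffmpeg ffprobe && quickdesign init --no-doctor
```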

For one-shot use without a global install:

```bash
npx -y @quickdesign/cli init
```

## Quickstart

```bash
# After `quickdesign init` you're already logged in. Verify:
quickdesign whoami

# --- Spy Brands ---------------------------------------------------------
quickdesign spy brands --search "Kizik" --human
quickdesign spy brand-ads "<brand-id>" --status active --sort most_impressions --limit 5

# --- Image: studio shot, save to disk -----------------------------------
quickdesign image generate \
  --prompt "studio photo of a silver bracelet on white background" \
  --model nano-banana-2 --wait -o ./bracelet.jpg

# --- Video: Seedance 2.0 r2v with two reference images ------------------
quickdesign video generate --provider seedance \
  --reference-image https://cdn.example.com/bracelet.jpg \
  --reference-image https://cdn.example.com/model.jpg \
  --prompt "@Image2 wearing @Image1, slow catwalk" \
  --aspect-ratio 9:16 --duration 5 --wait -o ./catwalk.mp4

# --- Smart Ad Creator: 16 concepts in parallel --------------------------
quickdesign ad-creator advantage-plus \
  --product-url https://kizik.com/products/bowen-black --wait -o ./ads
ls ./ads/   # one .jpg per completed concept

# --- Brand DNA (Claude-streamed) ----------------------------------------
quickdesign brand dna https://kizik.com

# --- Your designs -------------------------------------------------------
# A prod default key ships in the binary; this export overrides it.
export QUICKDESIGN_SUPABASE_ANON_KEY="<your supabase anon key>"
quickdesign design list --limit 10
quickdesign design download "<id>" -o ./out.jpg
```

## Authentication

`quickdesign login` opens the default browser, waits for the QuickDesign web app to hand back a token, and writes it to:

```text
~/.config/quickdesign/auth.json  (0600)
```

The file holds both the access token and the refresh token, so later commands refresh an expired session without prompting you to log in again.
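
If you copy or restore this file between machines, its mode can change. A small sketch that puts it back to `0600`; `ensure_auth_perms` is a hypothetical helper, not a CLI command:

```bash
# Hypothetical helper: make sure auth.json is readable by its owner only.
ensure_auth_perms() {
  local file="${1:-$HOME/.config/quickdesign/auth.json}"
  if [ ! -f "$file" ]; then
    echo "no token file at $file" >&2
    return 1
  fi
  # `find -perm 600` prints the path only on an exact mode match.
  if [ -z "$(find "$file" -perm 600)" ]; then
    chmod 600 "$file"
  fi
}

# Example: ensure_auth_perms && quickdesign whoami
```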

**Manual paste fallback.** Some environments (corporate VPN, container, remote SSH, browsers that block HTTPS→localhost) can't deliver the token over the loopback handshake. While `quickdesign login` is running, the browser tab also displays the access token in a copy box — paste it into the same terminal where `login` is waiting, press Enter, and it accepts the token directly. Whichever path finishes first wins; the other is cancelled cleanly.

For CI, skip the browser entirely:

```bash
QUICKDESIGN_TOKEN=<supabase-jwt> quickdesign spy brands
# or
quickdesign login --token <supabase-jwt>
# or
cat my-token.txt | quickdesign login --token-stdin
```
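
A CI setup step might combine the environment token with `init --no-auth`. A minimal sketch, assuming your CI system injects `QUICKDESIGN_TOKEN` as a secret; `ci_bootstrap` is a hypothetical name:

```bash
# Hypothetical CI step: install, bootstrap without a browser, verify the token.
# QUICKDESIGN_TOKEN comes from a CI secret.
ci_bootstrap() {
  if [ -z "${QUICKDESIGN_TOKEN:-}" ]; then
    echo "QUICKDESIGN_TOKEN is not set" >&2
    return 1
  fi
  export QUICKDESIGN_TOKEN
  # Each step runs only if the previous one succeeded.
  npm install -g @quickdesign/cli &&
    quickdesign init --no-auth &&
    quickdesign whoami
}
```

Checking the variable first makes a missing secret fail at the top of the job instead of partway through it.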

Logout / inspect config:

```bash
quickdesign logout
quickdesign auth config show
quickdesign auth config set baseUrl http://localhost:3001   # local dev
```

## Environment variables

| Variable                        | Purpose                                                                                             |
| ------------------------------- | --------------------------------------------------------------------------------------------------- |
| `QUICKDESIGN_BASE_URL`          | Override API base URL (default `https://app.quickdesign.io`)                                        |
| `QUICKDESIGN_TOKEN`             | Override the stored token (takes precedence over `auth.json`)                                       |
| `QUICKDESIGN_SUPABASE_URL`      | Override Supabase REST base (default: prod project). Used only by `design` subcommands.             |
| `QUICKDESIGN_SUPABASE_ANON_KEY` | Supabase API key — accepts both the legacy anon JWT and the new `sb_publishable_...` key. Used by `design` subcommands (PostgREST-direct; RLS scopes to user) and token refresh. A prod default ships in the binary; override here or via `quickdesign auth config set supabase_anon_key <key>` (e.g. after a key rotation). |
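
These overrides can be scoped to a single command, which leaves `auth.json` and the rest of your shell session alone. A sketch using the local URL from the Development section; `qd_local` and `QD_LOCAL_TOKEN` are hypothetical names:

```bash
# Hypothetical wrapper: run one command against a local backend.
# QD_LOCAL_TOKEN is a made-up variable holding your local Supabase JWT.
qd_local() {
  QUICKDESIGN_BASE_URL="http://localhost:3001" \
  QUICKDESIGN_TOKEN="${QD_LOCAL_TOKEN:?set QD_LOCAL_TOKEN first}" \
    quickdesign "$@"
}

# Example: qd_local whoami
```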

## Commands

### `init` — bootstrap

| Command | Notes |
| --- | --- |
| `init [--force] [--skill-only] [--no-skill] [--no-auth] [--no-doctor] [--skill-dir <path>]` | One-shot setup: ffmpeg doctor + bundled Claude Code skill + browser login |

### `auth`

| Command                      | Notes                                              |
| ---------------------------- | -------------------------------------------------- |
| `login`                      | Browser OAuth + parallel terminal-paste fallback (CI flags: `--token`, `--token-stdin`, `--timeout <ms>`) |
| `logout`                     | Delete the stored token                            |
| `whoami`                     | Show the active user, token expiry, live ping      |
| `auth config show\|get\|set\|path` | Inspect / tweak the config file              |

### `spy` — Spy Brands

| Command | Notes |
| --- | --- |
| `brands [--search] [--limit]` | List / search brands |
| `brand <brandId>` | Fetch one brand |
| `brand-ads <brandId> [--status] [--sort] [--limit]` | List a brand's ads |
| `best-ads [--limit] [--category-id] [--status]` | Top ads cross-brand |
| `search <query>` | Convenience alias for brand search |
| `for-you` | Personalized feed (auth required) |
| `trending` | Trending feed |

### `image`

| Command | Notes |
| --- | --- |
| `generate --prompt … [--model] [--wait] [-o path]` | Async start + optional poll + optional save |
| `status <requestId>` | One-shot status check |
| `wait <requestId> [--timeout] [-o path]` | Resume polling on a job started earlier and optionally download |
| `result <requestId> [-o path]` | Fetch finished job result |
| `history [--limit]` | List past image jobs |
| `models` | Discover available image models |

### `video` — Sora 2 / Kling / Seedance 2.0 / UGC

| Command | Notes |
| --- | --- |
| `generate --provider <sora2\|kling\|seedance\|ugc> --prompt … [--image \| --reference-image…] [--audio] [--duration] [--aspect-ratio] [--resolution] [--wait] [-o path]` | Start + optional poll + optional save. Seedance 2.0 r2v is activated by `--reference-image` (1+). UGC requires both `--image` and `--audio`. |
| `status <provider> <jobId>` | One-shot status check |
| `wait <provider> <jobId> [--timeout] [-o path]` | Resume polling on a job started earlier (default timeout 30 min) and optionally download |
| `history <provider> [--limit] [--status]` | List jobs for a provider |
| `upscale --video <url> --provider <topaz\|bytedance> [--factor] [--wait] [-o path]` | Kick off a Topaz/ByteDance video upscale |
| `upscale-status <jobId>` | One-shot status check |
| `upscale-wait <jobId> [--timeout] [-o path]` | Resume polling on an upscale job |
| `upscale-history [--limit]` | List upscale jobs |
| `subtitle <video> [--style default\|tiktok\|minimal\|karaoke\|reels-pop] [--language] [--font-name] [--font-size] [--position] [--wait] [-o path]` | Burn karaoke-style auto-subtitles into a video (ElevenLabs ASR + libass; ~$0.03/min). Default preset: Montserrat 65px bold, 5 words/line, bottom-positioned, yellow highlight. Local files are auto-uploaded to R2. |
| `subtitle-status <jobId>` | One-shot status check |
| `subtitle-history [--limit]` | List subtitle jobs |
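
Since `subtitle` uploads local files itself, it can be chained onto a freshly downloaded clip. A minimal sketch, assuming `--image` and `--audio` are given as URLs and that a failed job exits non-zero; `ugc_with_subtitles` is a hypothetical helper:

```bash
# Hypothetical helper: generate a UGC clip, then burn subtitles into it.
# Assumptions: image and audio are URLs; a failed job exits non-zero.
ugc_with_subtitles() {
  local image="$1" audio="$2" prompt="$3" out="$4"
  local raw="${out%.mp4}.raw.mp4"   # intermediate clip without subtitles

  quickdesign video generate --provider ugc \
    --image "$image" --audio "$audio" --prompt "$prompt" \
    --wait -o "$raw" &&
    quickdesign video subtitle "$raw" --style tiktok --wait -o "$out"
}

# Example (placeholder URLs):
# ugc_with_subtitles https://cdn.example.com/model.jpg \
#   https://cdn.example.com/voice.mp3 "talking to camera" ./ugc.mp4
```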

### `brand`

| Command | Notes |
| --- | --- |
| `scrape <url>` | Sync scrape — returns colors, fonts, logo, description |
| `dna <url> [--output json\|events]` | Full Brand DNA via Claude (SSE). Prints the final JSON by default; `--output events` emits every frame as NDJSON (intended for agents) |
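
NDJSON puts one JSON object on each line, so the event stream can be consumed as it arrives. A sketch that logs frames without assuming anything about their fields; `dna_log` is a hypothetical helper:

```bash
# Hypothetical helper: append each NDJSON frame to a log file, report
# progress on stderr, and print the total frame count on stdout.
dna_log() {
  local url="$1" log="$2"
  : > "$log"   # start with an empty log
  quickdesign brand dna "$url" --output events | {
    n=0
    # The extra test keeps a last line that lacks a trailing newline.
    while IFS= read -r frame || [ -n "$frame" ]; do
      printf '%s\n' "$frame" >> "$log"
      n=$((n + 1))
      echo "frame $n received" >&2
    done
    echo "$n"
  }
}

# Example: dna_log https://kizik.com dna.ndjson
```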

### `ad-creator` — Smart Ad Creator

| Command | Notes |
| --- | --- |
| `concepts [--human]` | List available concept slugs |
| `analyze <product-url>` | Extract product name, images, features, audience |
| `generate --product-url --concept <slug> [--brand-kit] [--wait] [-o path]` | Single-concept async job |
| `advantage-plus --product-url [--brand-kit] [--wait] [-o dir]` | Fan out 16 concepts. With `-o <dir>`, every completed concept is saved to `<dir>/<concept>.jpg` |
| `status <requestId>` | One-shot status check |
| `wait <requestId> [--timeout] [-o path]` | Resume polling on a single ad job |
| `batch-status <batchId>` | One-shot batch status |
| `batch-wait <batchId> [--timeout] [-o dir]` | Resume polling on an Advantage+ batch and download every completed concept |
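
To render only a few concepts instead of all 16, you can loop over `generate` with slugs taken from `ad-creator concepts`. A minimal sketch; `generate_concepts` is a hypothetical helper:

```bash
# Hypothetical helper: render the given concept slugs one after another.
generate_concepts() {
  local url="$1" dir="$2" slug rc=0
  shift 2
  mkdir -p "$dir"
  for slug in "$@"; do
    # Keep going after a failure, but remember it for the return code.
    quickdesign ad-creator generate --product-url "$url" \
      --concept "$slug" --wait -o "$dir/$slug.jpg" || rc=1
  done
  return "$rc"
}

# Example: generate_concepts https://kizik.com/products/bowen-black ./ads "<slug-1>" "<slug-2>"
```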

### `design`

PostgREST-direct (user JWT + RLS). Requires `QUICKDESIGN_SUPABASE_ANON_KEY`.

| Command | Notes |
| --- | --- |
| `list [--limit] [--offset] [--category] [--assets-only] [--archived]` | Your designs (most recent first) |
| `get <id>` | Full row |
| `delete <id>` | Soft-delete (sets `isArchived = true`) |
| `download <id> -o <path>` | Save the design's image or video to disk |
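
`download` and `delete` can be combined to keep a local copy before archiving a design. A sketch, assuming `download` exits non-zero on failure; `backup_and_archive` is a hypothetical helper:

```bash
# Hypothetical helper: archive a design only after a non-empty copy exists.
# Assumption: download exits non-zero when it fails.
backup_and_archive() {
  local id="$1" file="$2"
  quickdesign design download "$id" -o "$file" &&
    [ -s "$file" ] &&
    quickdesign design delete "$id"   # soft delete: sets isArchived = true
}

# Example: backup_and_archive "<id>" ./backup.jpg
```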

### `meta` — Deploy to Meta + analytics

| Command | Notes |
| --- | --- |
| `accounts` / `pages` / `pixels` | Connected ad accounts, FB pages, pixels |
| `campaigns [--account]` / `adsets` | Campaign / ad-set listing |
| `insights` / `report` / `radar` | Performance analytics (radar: `--compute` for fresh grades) |
| `publish --account … --page … --design … [--wait]` | Publish designs as PAUSED Meta ads |
| `publish-status <jobId>` | Poll a publish job |
| `settings` | Stored Meta account settings |

### `cost` — credit pricing

| Command | Notes |
| --- | --- |
| `cost [slug] [--category <c>] [-d <sec>] [-r <res>] [--num <n>] [--json]` | Model pricing from the live registry; with a slug + params computes the exact credit cost |
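
To compare prices before starting a job, the same slug can be quoted at several durations. A small sketch, assuming the slug belongs to a model priced by duration; `price_durations` is a hypothetical helper:

```bash
# Hypothetical helper: print one JSON quote per duration (in seconds).
# Assumption: the slug names a model whose price depends on -d.
price_durations() {
  local slug="$1" sec
  shift
  for sec in "$@"; do
    quickdesign cost "$slug" -d "$sec" --json || return 1
  done
}

# Example: price_durations "<slug>" 5 10
```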

## Long-running jobs

Video generations and Advantage+ batches commonly take 5–15 minutes. The CLI is polling-only (no inbound webhook into your laptop), so you have three options:

**1. Block in the foreground.** Pass `--wait -o ./out.mp4` and the CLI polls and downloads in one step. `--timeout <ms>` caps the wait (default 15 min for video, 30 min for upscale and batches; the standalone `video wait` command defaults to 30 min).

**2. Fire-and-forget, resume later.** Start the job, capture the request id, walk away, then resume:

```bash
# start (returns immediately) and persist the request id
JOB=$(quickdesign video generate --provider seedance \
  --image https://cdn/foo.jpg --prompt "..." | jq -r '.request_id')
echo "$JOB" > /tmp/myjob.id

# minutes later: same shell, another terminal, or even a cron tick
JOB=$(cat /tmp/myjob.id)   # a new shell won't have $JOB set
quickdesign video wait seedance "$JOB" --timeout 1800000 -o ./out.mp4
```

`wait` re-polls the BFF (backend-for-frontend), downloads the result when it is ready, and prints the same JSON shape as `--wait` would have.

**3. Background it.** `nohup quickdesign video generate ... --wait -o ./out.mp4 > job.log 2>&1 &` then `tail -f job.log`.

For Advantage+ batches, use `ad-creator batch-wait <batchId> -o ./ads`. It works the same way but downloads every completed concept to the directory.

The job state itself lives in the BFF (`ugc_video_jobs` / `image_generation_jobs` tables) so you can leave a job for hours and pick it up later. Result URLs (R2) don't expire.
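
Because the state is server-side, an interrupted or timed-out `wait` can simply be run again. A minimal retry sketch; `resume_video` is a hypothetical helper:

```bash
# Hypothetical helper: retry `video wait` up to N times (default 3),
# 10 minutes per attempt, until the output file has been downloaded.
resume_video() {
  local provider="$1" job="$2" out="$3" tries="${4:-3}" i=1
  while [ "$i" -le "$tries" ]; do
    quickdesign video wait "$provider" "$job" --timeout 600000 -o "$out" || true
    if [ -s "$out" ]; then
      return 0
    fi
    echo "attempt $i of $tries did not finish" >&2
    i=$((i + 1))
  done
  return 1
}

# Example: resume_video seedance "<jobId>" ./out.mp4
```

The sketch does not tell a timeout apart from a failed job, so the attempt cap keeps it from looping forever.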

## Claude Code skill

The npm package bundles a complete Claude Code skill (`SKILL.md` + per-domain reference docs covering image / video / Spy Brands / Brand DNA / UGC pipelines). The recommended way to install it is `quickdesign init` (see [Install](#install)) — it copies the bundle into `~/.claude/skills/quickdesign/` and Claude Code picks it up on the next session.

If you want to inspect or copy it manually instead, the bundled source lives at:

```text
$(npm root -g)/@quickdesign/cli/skills/quickdesign/
```
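
A manual copy could look like the sketch below, which refuses to touch an existing target much as `init` does without `--force`. `copy_skill` is a hypothetical helper and assumes a global npm install:

```bash
# Hypothetical helper: copy the bundled skill by hand.
# Assumption: the CLI was installed with `npm install -g`.
copy_skill() {
  local dest="${1:-$HOME/.claude/skills/quickdesign}" src
  src="$(npm root -g)/@quickdesign/cli/skills/quickdesign"
  if [ -e "$dest" ]; then
    echo "$dest already exists; not overwriting" >&2
    return 1
  fi
  mkdir -p "$(dirname "$dest")" && cp -R "$src" "$dest"
}

# Example: copy_skill
```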

Once installed, asking Claude Code things like *"generate a UGC ad for this product page"* or *"analyze Kizik's recent ads"* will route through the skill, which calls `quickdesign …` on your behalf.

## Development

```bash
git clone https://github.com/ottasilver/quickdesign-cli
cd quickdesign-cli
npm install
npm run build
npm link                           # makes `quickdesign` available on PATH

# point at a local BFF
export QUICKDESIGN_BASE_URL=http://localhost:3001
export QUICKDESIGN_TOKEN="<your local supabase jwt>"

quickdesign whoami
quickdesign spy brands --search anything --limit 3 --human
```

## Releasing

Publishes are automated via GitHub Actions (`.github/workflows/publish.yml`). A tag push to `main` triggers `npm publish`.

One-time repo setup (maintainers):

1. Create a [granular access token](https://www.npmjs.com/settings/~/tokens) on npm — scope `@quickdesign`, read+write, bypass-2FA.
2. Add it to the repo as a GitHub secret named `NPM_TOKEN` (Settings → Secrets and variables → Actions).

Cut a release:

```bash
# bump the version, commit, and tag
npm version patch        # or: minor / major
git push --follow-tags   # CI takes over, runs build + publish

# dry run via the GitHub CLI (or trigger it from the Actions UI):
gh workflow run publish.yml -f dry_run=true
```

The workflow also verifies that the git tag matches `package.json#version` before publishing, so a `v0.1.2` tag with `0.1.1` in `package.json` fails loudly rather than mis-tagging the release.
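
A similar check can be run locally before pushing. This is a sketch rather than the workflow's actual step; it assumes tags take the form `v<version>`, and `check_tag` is a hypothetical helper:

```bash
# Hypothetical helper: fail unless the tag equals "v" + package.json version.
# Assumption: release tags look like v0.1.2. Run from the repo root.
check_tag() {
  local tag="$1" version
  version="$(node -p "require('./package.json').version")" || return 1
  if [ "$tag" != "v$version" ]; then
    echo "tag $tag does not match package.json ($version)" >&2
    return 1
  fi
}

# Example: check_tag "$(git describe --tags --exact-match)" && git push --follow-tags
```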

## Roadmap

- **v0.1** ✅ — Auth (browser OAuth + token fallbacks), `spy`, `image`, Claude Code skill
- **v0.2** ✅ — `video` (Sora 2 / Kling / Seedance 2.0 incl. r2v / UGC + upscale), `brand`
  (scraper + SSE DNA), `ad-creator` (single + advantage+), `design` (list / get / delete /
  download — PostgREST-direct)
- **v0.3** ✅ — `init` bootstrap (doctor + bundled skill + login), `video subtitle` (auto-subtitle / karaoke), refresh-token handling, browser-OAuth Chrome PNA fix + parallel terminal-paste fallback
- **v0.4** — local-file sources (`--image ./foo.jpg`) via auto-upload to R2
- **v1.0** — plugins, opt-in telemetry, Homebrew tap

## License

MIT
